# Real world prompting

Welcome to Anthropic's comprehensive real-world prompting tutorial. This course is designed for experienced developers who have already dipped their toes into prompt engineering, particularly those who have completed our **[Prompt engineering interactive tutorial](../prompt_engineering_interactive_tutorial/README.md)**. If you haven't gone through that tutorial yet, we strongly recommend doing so before continuing, as it explores a range of prompting techniques in depth through hands-on exercises.

Across five lessons, you will learn how to incorporate key prompting techniques into complex, real-world prompts. We recommend starting with the [Prompting recap](./01_prompting_recap.ipynb) lesson and working through the rest in order, as each lesson builds on concepts taught in the previous ones.

## Table of contents
* [Prompting recap](./01_prompting_recap.ipynb)
* [Medical prompt walkthrough](./02_medical_prompt.ipynb)
* [Prompt engineering process](./03_prompt_engineering.ipynb)
* [Call summarizing prompt walkthrough](./04_call_summarizer.ipynb)
* [Customer support bot prompt walkthrough](./05_customer_support_ai.ipynb)
